# GL Reconciler — managed-agent template

## Overview

Finds breaks between the general ledger (GL) and the subledger for a given trade date and set of asset classes, traces each break to its root cause, and produces an exception report for controller sign-off.
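
A minimal sketch of what finding a break means, assuming both sides have already been reduced to balances for one trade date, keyed by account and asset class. The key shape, the `find_breaks` helper, the `kind` labels, the tolerance, and the sample balances are all hypothetical and are not the template's own logic.

```python
from decimal import Decimal


def find_breaks(gl, subledger, asset_classes, tolerance=Decimal("0.01")):
    """Hypothetical helper: compare {(account, asset_class): Decimal} maps."""
    breaks = []
    # Walk the union of keys so a position present on only one side is caught.
    for key in sorted(gl.keys() | subledger.keys()):
        account, asset_class = key
        if asset_class not in asset_classes:
            continue
        # A missing side counts as zero when computing the difference.
        diff = gl.get(key, Decimal(0)) - subledger.get(key, Decimal(0))
        if key not in gl:
            kind = "missing_in_gl"
        elif key not in subledger:
            kind = "missing_in_subledger"
        elif abs(diff) > tolerance:  # assumed tolerance
            kind = "amount_mismatch"
        else:
            continue
        breaks.append({"account": account, "asset_class": asset_class,
                       "kind": kind, "diff": diff})
    return breaks


# Illustrative balances, not real data.
gl = {("1000", "equities"): Decimal("500.00"),
      ("2000", "bonds"): Decimal("75.00")}
subledger = {("1000", "equities"): Decimal("480.00"),
             ("2000", "bonds"): Decimal("75.00"),
             ("3000", "equities"): Decimal("10.00")}
found = find_breaks(gl, subledger, {"equities", "bonds"})
```

`Decimal` is used instead of `float` so binary rounding error does not show up as a false break.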

This directory is the Managed Agent cookbook for `POST /v1/agents`. It shares its source with the [`gl-reconciler`](../../plugins/agent-plugins/gl-reconciler) Cowork plugin.

## Deploy

```bash
export ANTHROPIC_API_KEY=sk-ant-...
export GL_MCP_URL=...           # read-only GL MCP
export SUBLEDGER_MCP_URL=...    # read-only subledger MCP
# run from this directory: the script path is relative to it
../../scripts/deploy-managed-agent.sh gl-reconciler
```

## Steering events

See [`steering-examples.json`](./steering-examples.json). Start a session with a trade date and an asset-class list; follow-up events can re-trace a single break.
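
A rough sketch of the opening event, to show what it needs to carry. The helper name is hypothetical; the text follows the `gl-reconciler` steering event in the cookbook index, `Reconcile GL vs subledger, trade date <D>, classes: <list>`. Treat `steering-examples.json` as the reference for the real shape.

```python
from datetime import date


def kickoff_event(trade_date, asset_classes):
    """Opening event: scope the run to one date and some classes."""
    if not asset_classes:
        raise ValueError("at least one asset class is required")
    classes = ", ".join(sorted(set(asset_classes)))  # dedupe, stable order
    return (
        f"Reconcile GL vs subledger, trade date {trade_date.isoformat()}, "
        f"classes: {classes}"
    )


# Illustrative values.
first = kickoff_event(date(2024, 3, 28), ["equities", "bonds", "equities"])
```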

## Security & handoffs

This agent reads counterparty and custodian statements. Outsiders write these documents, so they may carry adversarial instructions. The template is structured so that a payload in one of them cannot reach a shell, a write tool, or a firm system:

| Tier | Touches untrusted docs? | Tools | Connectors |
|---|---|---|---|
| **`reader`** | **Yes** | `Read`, `Grep` only | None |
| **Orchestrator** | No | `Read`, `Grep`, `Glob`, `Agent` | Read-only GL + subledger MCPs |
| **`resolver`** (Write-holder) | No | `Read`, `Write`, `Edit` | None |
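
The table reduces to one rule: a tier that touches untrusted documents holds no write tool, no shell, and no connector. A minimal sketch of checking that rule, with tools and connectors copied from the table. The `violations` helper, the dictionary layout, and `Bash` as the shell tool's name are assumptions.

```python
# Tools and connectors mirror the table; the layout is assumed.
TIERS = {
    "reader": {"untrusted": True, "tools": {"Read", "Grep"},
               "connectors": set()},
    "orchestrator": {"untrusted": False,
                     "tools": {"Read", "Grep", "Glob", "Agent"},
                     "connectors": {"internal-gl", "subledger"}},
    "resolver": {"untrusted": False, "tools": {"Read", "Write", "Edit"},
                 "connectors": set()},
}

# "Bash" is an assumed name for the shell tool.
FORBIDDEN_WITH_UNTRUSTED = {"Write", "Edit", "Bash"}


def violations(tiers):
    """Hypothetical check: name each untrusted tier that is over-privileged."""
    return [
        name
        for name, tier in tiers.items()
        if tier["untrusted"]
        and (tier["tools"] & FORBIDDEN_WITH_UNTRUSTED or tier["connectors"])
    ]


problems = violations(TIERS)
```

A check like this could run before deploy, so that granting `Write` or a connector to `reader` fails loudly instead of quietly removing the isolation.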

The `reader` returns only length-capped JSON, which `scripts/validate.py` checks against a schema. The `critic` independently re-verifies each break against trusted sources before the orchestrator hands the verified set to the `resolver`. The `resolver` writes the exception report to `./out/` and never opens an outsider file.

**Handoff:** to feed verified breaks into Month-End Closer, the orchestrator emits a `handoff_request` for `month-end-closer` in its final output. `scripts/orchestrate.py` (or your Temporal/Airflow worker) routes that request as a new steering event. See the script for the allowlist and payload-validation pattern.

**Out of scope:** nothing in this template writes to a system of record. Ledger adjustments require human approval outside the agent.
